# Browser Use Demo - Test Suite

Test suite for the refactored Browser Use Demo, covering message rendering, Streamlit helpers, end-to-end integration, and edge cases.

## Installation

```bash
# Install test dependencies
pip install -r test-requirements.txt

# Or install the package in editable mode with its test extras
pip install -e ".[test]"
```

## Running Tests

### Run all tests
```bash
pytest tests/
```

### Run with coverage report
```bash
pytest tests/ --cov=browser_tools_api_demo --cov-report=html
# Open htmlcov/index.html to view the coverage report
```

### Run a specific test file
```bash
pytest tests/test_message_renderer.py -v
```

### Run a specific test class or method
```bash
pytest tests/test_message_renderer.py::TestMessageRenderer -v
pytest tests/test_message_renderer.py::TestRenderMethod::test_render_string_message -v
```

### Run tests by marker
```bash
# Run only integration tests
pytest -m integration

# Run everything except integration tests
pytest -m "not integration"

# Run only tests carrying the asyncio marker
pytest -m asyncio
```
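`integration` is not a built-in pytest marker, so it has to be registered somewhere. A minimal sketch of one way pytest lets you register it, in a `conftest.py`; the description string is illustrative:

```python
# conftest.py (sketch)
def pytest_configure(config):
    """Register the custom marker so pytest recognizes it."""
    config.addinivalue_line(
        "markers",
        "integration: end-to-end tests that span several components",
    )
```

Tests then opt in with `@pytest.mark.integration`. An unregistered marker triggers a warning, or an error under `--strict-markers`.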

## Test Structure

```
tests/
├── conftest.py                      # Shared fixtures and mocks
├── test_message_renderer.py         # MessageRenderer class tests (~300 test cases)
├── test_streamlit_helpers.py        # Helper function tests (~150 test cases)
└── test_integration.py              # End-to-end integration tests (~50 test cases)
```

## Test Coverage

The test suite covers:

### MessageRenderer (`test_message_renderer.py`)
- Initialization with various state configurations
- Rendering all message types (`str`, `dict`, `ToolResult`)
- Conversation history rendering with complex structures
- Edge cases: empty messages, `None` values, circular references
- Error handling: malformed data, missing fields, exceptions
- Unicode and special character handling
- Performance with large messages

### Streamlit Helpers (`test_streamlit_helpers.py`)
- `setup_state()` with fresh and partially initialized state
- Environment variable handling (present, missing, or invalid)
- Lambda evaluation during state initialization
- `get_or_create_event_loop()` with various loop states
- `authenticate()` with different providers and key states
- Concurrent access and thread safety
- Error recovery scenarios

### Integration Tests (`test_integration.py`)
- Complete message rendering pipeline
- State initialization and persistence
- Event loop management with async operations
- Error propagation across components
- Full user interaction workflow
- Performance with large datasets (1000+ messages)
- Deeply nested content structures

## Edge Cases Covered

1. **Boundary Conditions**
   - Empty strings, lists, and dictionaries
   - Single-item collections
   - Very large inputs (messages of 100k+ characters)
   - `None` values

2. **Type Mismatches**
   - Wrong types for expected fields
   - Missing required fields
   - Extra unexpected fields
   - Invalid message structures

3. **State Inconsistencies**
   - Tools referenced but missing from `session_state`
   - Partially initialized state
   - Concurrent modifications
   - Corrupted state

4. **Error Conditions**
   - Import errors
   - `asyncio` exceptions
   - Environment variable errors
   - Lambda evaluation failures
   - Base64 decode errors

5. **Performance Edge Cases**
   - Very large message histories (1000+ messages)
   - Deeply nested content (100+ levels)
   - Circular references
   - Unicode and special characters
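Several of these inputs can be generated rather than written by hand. A minimal sketch; the builder names are illustrative, and this is not the suite's actual fixture data.

```python
def circular_message():
    """Hypothetical builder: a message whose content list contains itself."""
    message = {"role": "user", "content": []}
    message["content"].append(message)
    return message


def nested_content(depth=100):
    """Hypothetical builder: wrap a text block in `depth` extra levels."""
    node = {"type": "text", "text": "leaf"}
    for _ in range(depth):
        node = [node]
    return node


def large_history(count=1000):
    """Hypothetical builder: alternate user and assistant messages."""
    roles = ("user", "assistant")
    return [{"role": roles[i % 2], "content": f"message {i}"} for i in range(count)]


def huge_message(size=100_000):
    """Hypothetical builder: one message with `size` characters."""
    return {"role": "user", "content": "x" * size}
```

The circular case matters because naive recursion over it never reaches a leaf, and `json.dumps` rejects it with a `ValueError`.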

## Mocking Strategy

### Streamlit Components
All Streamlit components are mocked so tests run without a Streamlit server:
- `st.session_state`
- `st.chat_message`
- `st.markdown`, `st.write`, `st.error`, `st.code`, `st.image`
- `st.chat_input`, `st.stop`
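Most of these calls can be plain `MagicMock` attributes, but `st.session_state` needs both key and attribute access, and `st.stop` should halt execution. A minimal sketch; `FakeSessionState`, `StopCalled`, and `make_mock_streamlit` are hypothetical names, and the `mock_streamlit` fixture may be built differently.

```python
from unittest.mock import MagicMock


class StopCalled(Exception):
    """Hypothetical exception raised in place of halting the script."""


class FakeSessionState(dict):
    """Hypothetical dict that also exposes its keys as attributes."""

    def __getattr__(self, name):
        try:
            return self[name]
        except KeyError as exc:
            raise AttributeError(name) from exc

    def __setattr__(self, name, value):
        self[name] = value


def make_mock_streamlit():
    """Hypothetical factory for a Streamlit stand-in."""
    st = MagicMock()
    st.session_state = FakeSessionState()
    st.chat_input.return_value = None  # simulate no user input
    st.stop.side_effect = StopCalled   # code after st.stop() must not run
    return st
```

`MagicMock` already supports the context manager protocol, so `with st.chat_message("user"):` works without extra setup.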

### External Dependencies
- `BrowserTool` - Mocked to avoid depending on Playwright
- `asyncio` event loops - Mocked so tests control loop state
- Environment variables - Patched via pytest's `monkeypatch` fixture
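A minimal sketch of the environment mocks. The `DEMO_API_KEY` variable is a placeholder. It swaps in `unittest.mock.patch.dict` for `monkeypatch` so it runs standalone.

```python
import os
from unittest.mock import patch


def test_key_present_and_missing():
    # DEMO_API_KEY is a placeholder variable name
    with patch.dict(os.environ, {"DEMO_API_KEY": "test-key"}):
        assert os.environ["DEMO_API_KEY"] == "test-key"
    # clear=True empties the environment inside the block, then restores it
    with patch.dict(os.environ, {}, clear=True):
        assert os.getenv("DEMO_API_KEY") is None
```

With pytest, `monkeypatch.setenv("DEMO_API_KEY", "test-key")` and `monkeypatch.delenv("DEMO_API_KEY", raising=False)` cover the same two cases and are undone after each test.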

## Fixtures

Key fixtures provided in `conftest.py`:

- `mock_streamlit` - Complete Streamlit mock setup
- `mock_browser_tool` - `BrowserTool` mock
- `sample_tool_result` - Various `ToolResult` configurations
- `sample_messages` - Varied message structures
- `edge_case_messages` - Messages designed to trigger edge cases
- `mock_asyncio_loop` - Controlled event loop
- `mock_environment` - Sets environment variables
- `clean_environment` - Removes environment variables

## Continuous Integration

To run tests in CI:

```bash
# Install dependencies
pip install -e ".[test]"

# Run tests with coverage
pytest tests/ --cov=browser_tools_api_demo --cov-report=xml --cov-report=term

# Generate a coverage badge (requires the coverage-badge package)
coverage-badge -o coverage.svg
```

## Contributing

When adding new features or refactoring:
1. Add corresponding tests for new functionality
2. Ensure all edge cases are covered
3. Run the full test suite before committing
4. Maintain >95% code coverage
5. Update this README if test structure changes